# Security and data handling
Source: https://claude.com/docs/government/security/security-and-data-handling

Review how Claude for Government handles data: sandbox isolation, network traffic, approvals, connector credentials, telemetry, web search, and local storage.

> **Who this is for:** Security, compliance, and IT reviewers who are assessing Claude for Government for their agency, and administrators who need to explain the product's runtime behavior.

This page answers the security and data-handling questions that come up most often during agency security review. The [Claude Desktop application](#claude-desktop) and the standalone [Claude Code command-line tool](#claude-code-command-line-tool) each have their own section. For assurance materials such as the security architecture overview, SOC 2 Type 2 report, and penetration testing summary, request access through the [Anthropic Trust Center](https://trust.anthropic.com).

> [!NOTE]
>
> These cases are covered on other pages:
>
> * **What each setting does**: see [Available settings](/docs/government/config/settings)
> * **Installing the app and managing it on devices**: see [Connect Claude Desktop to Claude for Government](/docs/government/deploy-desktop/configure)
> * **The admin portal and the Compliance API**: see [Organization administration](/docs/government/org-admin/overview) and [Tenant administration](/docs/government/tenant-admin/overview)
> * **What Ask Claude in the admin portal reads and keeps**: see [Ask Claude in the admin portal](/docs/government/ask-claude)

## Claude Desktop

The sections below cover the Claude Desktop application, which offers three ways to work with Claude: **Chat** for simple conversations, **Cowork** for longer tasks with a local workspace folder, and **Code** for software development. With the [**Standard** home](/docs/government/config/settings#claude-desktop-home), a message sent from the home screen [starts a Cowork session](/docs/third-party/claude-desktop/unified-claude#what-users-see-with-unified-claude) on a device that can run Cowork.

Computer use, where Claude sees the screen and controls the mouse and keyboard, isn't available in Claude Desktop on Claude for Government. The [built-in browser and Claude in Chrome](/docs/third-party/claude-desktop/browser) aren't available either. In Code, Claude can still [preview an app](https://code.claude.com/docs/en/desktop#preview-your-app) from a local development server.

### Sandbox and isolation

In Cowork, and for the file-analysis steps in Chat, the Claude Desktop application runs shell commands and model-written code inside a dedicated local virtual machine. In Claude for Government, this sandbox is always the execution path for the code and shell commands that Claude runs in Chat and Cowork. The agent loop, built-in file tools, web fetch, and the connector client run in the Claude Desktop application on the user's device. Code sessions run on the workstation itself rather than in the virtual machine, as described under [Code in Claude Desktop](#code-in-claude-desktop). For the detailed threat model and isolation design, request the security architecture overview through the [Anthropic Trust Center](https://trust.anthropic.com).

The virtual machine's traffic leaves from the device's own IP address, but endpoint security software on the device doesn't see processes inside it. On Claude Desktop 6.6395.1 or later for macOS and Windows, your agency can [run an approved vendor's endpoint detection and response (EDR) sensor inside the virtual machine](https://support.claude.com/en/articles/17828685-run-your-endpoint-detection-and-response-edr-sensor-in-claude-cowork-on-claude-desktop), in beta. Add `coworkEDRIntegration` (the path of the vendor's package on the device) and `coworkEDRIntegrationVendor` (the vendor's ID) beside `bootstrapUrl` in your computer-level [macOS](/docs/government/deploy-desktop/configure#macos) profile or machine-wide [Windows](/docs/government/deploy-desktop/configure#windows) policy. The sensor can send prompts, files, and Claude's responses to your EDR vendor, and [**Allowed network hosts**](/docs/government/config/settings#allowed-network-hosts) doesn't limit its traffic.
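
The following sketch shows the two EDR keys sitting beside `bootstrapUrl` and checks that both are set before a profile is deployed. The key names come from this page. All three values are placeholders, the helper `missing_edr_keys` is hypothetical, and storing the values as strings is an assumption. The output is only the settings dictionary, not a complete configuration profile.

```python
import plistlib

# Key names come from this page; every value is a hypothetical placeholder.
settings = {
    "bootstrapUrl": "https://claude.example.gov/placeholder",
    "coworkEDRIntegration": "/Library/Example/edr-sensor-package",
    "coworkEDRIntegrationVendor": "example-vendor-id",
}

EDR_KEYS = ("coworkEDRIntegration", "coworkEDRIntegrationVendor")


def missing_edr_keys(profile):
    """Hypothetical helper: list the EDR keys that are absent or empty."""
    return [key for key in EDR_KEYS if not profile.get(key)]


# Render the dictionary as XML property-list text (assumes string values).
payload = plistlib.dumps(settings).decode("utf-8")
print(missing_edr_keys(settings))  # []
print(payload)
```

Take the real package path and vendor ID from your EDR vendor and the linked support article.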

Shell commands that Claude runs in the sandbox work on the folders the user has attached, a scratch area, and read-only reference material (such as skill and plugin directories). Shell commands cannot work on the rest of the user's files.

* **Attached folders.** When a user attaches a local folder to a Cowork session, the entire folder is made available to that session's sandbox as a filesystem mount, so changes Claude makes are written directly to the folder on disk. For mapped drives, see [Network drives on Windows](/docs/third-party/claude-desktop/local-access#network-drives-on-windows).
* **Attached files.** Files the user attaches individually to a conversation are copied or hard-linked into a per-conversation uploads directory and mounted read-only. When a file is hard-linked rather than copied, edits made to the original while the conversation is open can be visible to the conversation.
* **Folder restrictions.** Administrators can restrict which local folders users may attach with **Allowed workspace folders** on the [Config](/docs/government/config/settings#allowed-workspace-folders) page. The desktop client then refuses folders outside that list in the workspace picker, in requests Claude makes during a session, and in Claude's file tools. In Cowork, Claude's file tools may read and write in the listed folders. See [Desktop and filesystem access](/docs/third-party/claude-desktop/local-access) for how folder scoping is enforced.
* **File analysis in Chat.** Claude opens some attachment types, such as Excel and PowerPoint, by running code inside the sandbox. See [**Advanced file analysis in Chat**](/docs/government/config/settings#advanced-file-analysis-in-chat). You do not need to make Cowork available to get this capability. See [Chat in Claude Desktop](/docs/third-party/claude-desktop/chat#advanced-file-analysis) for how Chat handles file attachments.
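
The difference between a copied and a hard-linked attachment comes from general filesystem behavior, which this sketch demonstrates in a temporary folder. It does not reproduce the application's upload code. The file and folder names are hypothetical, and it assumes a filesystem that supports hard links.

```python
import os
import shutil
import tempfile
from pathlib import Path


def compare_copy_and_link():
    """Return (copy, link) contents after an in-place edit and after a replace."""
    with tempfile.TemporaryDirectory() as tmp:
        root = Path(tmp)
        original = root / "report.txt"  # hypothetical file name
        original.write_text("draft 1")

        uploads = root / "uploads"  # hypothetical stand-in for the uploads directory
        uploads.mkdir()
        copied = uploads / "copied.txt"
        linked = uploads / "linked.txt"
        shutil.copyfile(original, copied)  # independent copy of the bytes
        os.link(original, linked)  # second name for the same file data

        # Editing in place changes the data that both names share.
        original.write_text("draft 2")
        after_edit = (copied.read_text(), linked.read_text())

        # Saving by writing a new file and renaming it leaves the link on the old data.
        replacement = root / "report.tmp"
        replacement.write_text("draft 3")
        os.replace(replacement, original)
        after_replace = (copied.read_text(), linked.read_text())

        return after_edit, after_replace


print(compare_copy_and_link())
# (('draft 1', 'draft 2'), ('draft 1', 'draft 2'))
```

A hard link reflects edits written in place, but not a save that replaces the original with a new file, so whether an edit shows through can depend on how the editing program saves.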

### Code in Claude Desktop

Code sessions use Claude Code built into the desktop application and run on the user's workstation itself, not in the virtual machine. The shell commands Claude runs during a Code session execute on the workstation's own operating system under the user's own account.

On macOS and Linux, those shell commands run inside an operating-system-level sandbox that the application builds from your organization's **Allowed network hosts** and **Allowed workspace folders** settings on the [Config](/docs/government/config/settings#allowed-network-hosts) page. The sandbox is in place whenever either setting restricts access, which the default configuration does.

Inside the sandbox, a command can create or change files in the session's folder, the other folders **Allowed workspace folders** permits, and temporary locations. Unless [**Block reads outside workspace folders**](/docs/government/config/settings#block-reads-outside-workspace-folders) (Claude Desktop 1.46388.1 or later) is on, the command can also read any file on the device that the user's account can open. By default, sandboxed commands run without asking the user first.

A user can [exempt specific commands from this sandbox](https://code.claude.com/docs/en/sandbox-setup#run-commands-outside-the-sandbox-with-excludedcommands) in a Claude Code settings file, and an exempted command runs outside the sandbox under the [permission mode](https://code.claude.com/docs/en/permission-modes) the user selects for the session. In their own Claude Code settings, a user can also [widen which files sandboxed commands can read or change](https://code.claude.com/docs/en/settings-reference#sandbox-filesystem). The sandbox limits Claude, not a user who chooses to loosen it.
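
These rules can be modeled roughly as follows, which may help when reasoning about a proposed configuration. This is not the application's enforcement code. The function names and paths are hypothetical, it ignores symbolic links and any loosening in the user's own settings, and it covers only the case where **Block reads outside workspace folders** is off.

```python
import posixpath
from pathlib import PurePosixPath


def is_within(path, folders):
    """True if path is one of the folders or sits below one (no symlink handling)."""
    target = PurePosixPath(posixpath.normpath(path))  # collapses ".." segments
    for folder in map(PurePosixPath, folders):
        if target == folder or folder in target.parents:
            return True
    return False


def sandbox_in_place(hosts_restricted, folders_restricted):
    """Either restriction is enough to put the sandbox in place."""
    return hosts_restricted or folders_restricted


def can_write(path, writable_folders):
    """Writes stay inside the session, permitted, and temporary folders."""
    return is_within(path, writable_folders)


def can_read(path):
    """With blocking off, any file the user's account can open is readable."""
    return True


# Hypothetical session folder, other permitted folder, and temporary location.
writable = ["/home/alex/repo", "/home/alex/shared", "/tmp"]
print(can_write("/home/alex/repo/main.py", writable))  # True
print(can_write("/home/alex/repo/../notes.txt", writable))  # False
print(can_read("/home/alex/notes.txt"))  # True
```

The last line is the case to note: write access is narrow, while read access is not unless **Block reads outside workspace folders** is on.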

* **Windows.** On Windows, there is no operating-system-level sandbox for Code sessions. Shell commands run directly on the device under the [permission mode](https://code.claude.com/docs/en/permission-modes) the user selects for the session and under your agency's own endpoint and network controls. The **Allowed network hosts** and **Allowed workspace folders** settings do not confine what those commands can reach, read, or change.
* **Linux.** On Linux, the sandbox requires the `bubblewrap` and `socat` packages, so install both on each workstation as described under [Prerequisites](https://code.claude.com/docs/en/sandbox-setup#set-up-linux-and-wsl2) in the Claude Code documentation. If either package is missing or the sandbox cannot start, shell commands can run outside it, as they do on Windows.
* **Container workspaces.** In container-based Linux environments, such as cloud development workspaces, the sandbox can fail to start, and shell commands in Code sessions can then fail with a `bwrap` error. To run Code sessions there, set **Shell command sandbox** to **Off** under **Advanced settings** in the **Claude Code** section of the [Config](/docs/government/config/settings#shell-command-sandbox) page, at the level that applies to the members who work in those environments, such as a [directory group](/docs/government/config/overview#group-specific-settings). **Off** applies to those members on every device they use, not only in the container workspaces, and it takes effect in the Code sessions that your organization's [Claude Code settings](/docs/government/config/settings#claude-code) reach. Shell commands in those Code sessions then run without the sandbox, under the permission mode the user selects for the session, as they do on Windows, and the **Allowed network hosts** and **Allowed workspace folders** settings no longer confine what those commands can reach or change. **Off** also turns the sandbox off in those members' sessions in the Claude Code command-line tool.
* **The terminal.** Claude's terminal tools type commands into the Code tab's terminal, which is the user's own shell (PowerShell on Windows). The app asks the user to approve each of those commands by default, and they run as the user, outside any sandbox. On macOS and Linux, Claude Desktop 4.23118.0 or later offers these tools in local sessions only where neither **Allowed network hosts** nor **Allowed workspace folders** restricts access. Administrators can turn these terminal tools off with the **Terminal panel tools** card on the [Config](/docs/government/config/settings#terminal-panel-tools) page. The [**Blocked shell commands**](/docs/government/config/settings#blocked-shell-commands) list does not block commands Claude types into the terminal, but the **Require approval for each command** sub-setting on the **Shell commands** card applies to them in every permission mode.
* **Folders and approval.** On every operating system, the application starts a Code session only in a folder that **Allowed workspace folders** permits when that setting is configured, and Claude's file reading and editing tools then refuse files outside the permitted folders, apart from files that Claude Code keeps for the session and reads of plugin files. Administrators can also require a prompt before Claude uses its shell tool, with the [**Require approval for each command**](/docs/government/config/settings#require-approval-for-each-command) sub-setting on the **Shell commands** card.
* **Remote and WSL sessions.** Code sessions in Claude for Government run on the local workstation by default. SSH remote sessions are off unless your agency allows specific hosts in Claude Code's managed settings on the device; see [Interaction with Claude Code managed settings on the device](/docs/third-party/claude-desktop/ssh-access#interaction-with-claude-code-managed-settings-on-the-device). On Windows devices set up through device management, Code sessions inside a Windows Subsystem for Linux (WSL) distribution are [off by default](/docs/third-party/claude-desktop/configuration#disablewslsessions).
* **Local sockets.** A command that talks to a local agent through a socket, such as git signing a commit with a key held in an SSH agent or a hardware-backed key manager, cannot reach that agent from inside the sandbox. On macOS, a user who needs such a command to work can list the agent's socket path under `sandbox.network.allowUnixSockets` in their Claude Code settings file, which keeps the command inside the sandbox. Every sandboxed command in that user's Code sessions can then ask the agent to sign or authenticate. Exempting the command instead carries a different risk: a sandboxed command can change files that git runs during a commit, such as hook scripts kept in the working tree, and a `git commit` exempted with `sandbox.excludedCommands` runs that code outside the sandbox. See [Sandbox settings](https://code.claude.com/docs/en/settings-reference#sandbox-settings) in the Claude Code documentation.
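
For the local socket case on macOS, this sketch adds one socket path to a settings object without disturbing other keys. It assumes that the dotted name `sandbox.network.allowUnixSockets` maps to nested JSON objects ending in a list of paths; confirm the shape in the Claude Code settings reference. The helper name and the socket path are hypothetical.

```python
import copy
import json


def allow_socket(settings, socket_path):
    """Hypothetical helper: return a copy of settings with socket_path listed once."""
    updated = copy.deepcopy(settings)
    # Assumption: the dotted setting name corresponds to this nesting.
    network = updated.setdefault("sandbox", {}).setdefault("network", {})
    sockets = network.setdefault("allowUnixSockets", [])
    if socket_path not in sockets:
        sockets.append(socket_path)
    return updated


# Hypothetical agent socket path.
updated = allow_socket({}, "/Users/alex/.ssh/agent.sock")
print(json.dumps(updated))
# {"sandbox": {"network": {"allowUnixSockets": ["/Users/alex/.ssh/agent.sock"]}}}
```

List only the socket the command needs, because the entry applies to every sandboxed command rather than to one.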

See [how your configuration reaches Code sessions](/docs/third-party/claude-desktop/code#how-configuration-reaches-a-code-session).
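
Because a missing package on Linux can leave shell commands running outside the sandbox, it may be worth checking for both prerequisites across the fleet. A minimal sketch, assuming the executables are on the user's `PATH` (the `bubblewrap` package provides the `bwrap` executable). The helper name is hypothetical.

```python
import shutil

# Package name mapped to the executable it installs.
REQUIRED = {"bubblewrap": "bwrap", "socat": "socat"}


def missing_packages(which=shutil.which):
    """Hypothetical helper: list packages whose executable is not found on PATH."""
    return [pkg for pkg, exe in REQUIRED.items() if which(exe) is None]


missing = missing_packages()
if missing:
    print("Missing sandbox prerequisites:", ", ".join(missing))
else:
    print("Both sandbox prerequisites are on PATH")
```

Finding both executables does not prove that the sandbox can start, for example in a container workspace, so confirm with a real Code session as well.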

If your agency also deploys Claude Code's own managed settings to the same devices:

* **Where your organization's [Claude Code settings](/docs/government/config/settings#claude-code) reach Code sessions**: Claude Code uses your organization's settings instead of the policy in the device's managed settings, such as hooks and permission rules, apart from the [keys Claude Code reads from every admin source](https://code.claude.com/docs/en/managed-settings#keys-read-from-every-admin-source). The restrictions Claude Desktop [applies as managed policy](/docs/third-party/claude-desktop/code-keys#applied-as-managed-policy) also apply, except where your organization's settings override them.
* **Where they don't**: the `parentSettingsBehavior` value in the device's managed settings determines whether the restrictions Claude Desktop [applies as managed policy](/docs/third-party/claude-desktop/code-keys#applied-as-managed-policy), including the sandbox, still apply alongside them. [Interaction with Claude Code's own managed settings](/docs/third-party/claude-desktop/code#interaction-with-claude-code%E2%80%99s-own-managed-settings) explains each value.

### Network egress, required domains, and proxies

You manage the egress allowlist with the **Allowed network hosts** setting on the [Config](/docs/government/config/settings#allowed-network-hosts) page.

For configuration and model inference, the application reaches the Claude for Government service hostname provided to your agency during onboarding. Sign-in happens in the user's default browser, which must reach that same hostname, the Claude for Government sign-in service (a separate host that your Anthropic representative provides), and your agency's identity provider. See the network prerequisites in [Connect Claude Desktop to Claude for Government](/docs/government/deploy-desktop/configure#network-access).

Claude for Government does not publish IP addresses for its service and sign-in hosts. The [IP addresses](https://platform.claude.com/docs/en/api/ip-addresses) page in the Claude API documentation covers the Claude API, not the Claude for Government hosts.

In Claude for Government, the app does not contact Anthropic-bound telemetry endpoints. It does reach the hosts listed under Non-essential services in [Required egress paths](/docs/third-party/claude-desktop/telemetry#required-egress-paths). If traffic to those hosts is blocked, the app runs without icons, previews, and widgets.
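
Since no IP addresses are published, a pre-rollout check has to work from hostnames. This sketch tries a direct TCP connection to each host passed on the command line. Port 443 is an assumption, and the script name, helper name, and example hostnames are hypothetical.

```python
import socket
import sys


def reachable(host, port=443, timeout=5.0):
    """Hypothetical helper: True if a direct TCP connection opens (port 443 assumed)."""
    try:
        with socket.create_connection((host, port), timeout=timeout):
            return True
    except OSError:  # covers name resolution failures, refusals, and timeouts
        return False


if __name__ == "__main__":
    # Pass the service host, the sign-in host, and the identity provider host.
    for name in sys.argv[1:]:
        print(name, "reachable" if reachable(name) else "blocked")
```

For example, run `python check_hosts.py service.example.gov signin.example.gov idp.example.gov` with your own hostnames. The check does not go through a proxy, so on a network that requires one it can report a host as blocked even though the browser or the app reaches it.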

* **Does Claude for Government depend on claude.ai or anthropic.com?** Sign-in, configuration, and model inference do not: none of the hosts they use are under either domain, so blocking `*.claude.ai` and `*.anthropic.com` leaves sign-in and inference working. A personal Claude account cannot sign in to Claude for Government, and a Claude for Government account cannot sign in to `claude.ai`, so there is no shared sign-in surface to restrict. Blocking these domains does affect the following:
  * **Component downloads.** Blocking `*.claude.ai` also blocks `downloads.claude.ai`. On devices installed with the standard installer, Chat conversations, Cowork tasks, and Code sessions then cannot start unless the app has already downloaded the components they need from that host. App updates often change one or both of those components, and the sandbox virtual machine that runs shell commands in Cowork and Advanced file analysis in Chat then cannot start until the app has downloaded the new versions from that host. Devices installed with the offline installer variant, which includes those components, are not affected.
  * **Web fetch in Code sessions.** On Claude Desktop versions earlier than 1.37937.0, [web fetch in Code sessions](/docs/third-party/claude-desktop/web-tools#web-fetch) first sends the page's hostname to `api.anthropic.com` and fails where that host is blocked.
  * **Automatic updates.** Automatic application updates use hosts under these domains, so an agency that blocks them distributes updates itself, as described under [Automatic updates](/docs/government/deploy-desktop/configure#automatic-updates). The hosts are listed under Auto-updates in [Required egress paths](/docs/third-party/claude-desktop/telemetry#required-egress-paths). See [**Block automatic updates**](/docs/government/config/settings#block-automatic-updates) and [**Restart deadline for updates**](/docs/government/config/settings#restart-deadline-for-updates).
* **Egress allowlist.** The allowlist governs outbound network access from the shell commands and package installs of Cowork sessions, which run in the sandbox virtual machine, from the sandboxed shell commands of Code sessions on macOS and Linux (see [Code in Claude Desktop](#code-in-claude-desktop)), and from the host-side web fetch tool in Chat and Cowork. It does not govern web search (which routes through the Claude for Government service) or connector traffic (covered under [Connectors](#connectors) below). When the list is empty or unset, package installs and page fetches from those tools fail. On Claude Desktop versions earlier than 2.37337.0, those tools can still reach the Claude for Government service address and, if you have set a **Telemetry endpoint** on the [Config](/docs/government/config/settings#telemetry-endpoint) page, that collector's host. The list accepts exact hostnames, wildcard patterns such as `*.example.com`, or `*` to allow all outbound traffic. See [Web search and web fetch](/docs/third-party/claude-desktop/web-tools) for the full allowlist semantics.
* **Proxies.** The desktop application [follows the operating system's proxy settings](/docs/third-party/claude-desktop/network-proxy), including PAC URLs. Where no proxy settings reach the Cowork sandbox, as on Linux, its commands connect directly. See [Network proxy](/docs/third-party/claude-desktop/network-proxy#traffic-that-bypasses-the-app-proxy) for the traffic that bypasses the proxy. TLS inspection at your proxy should work; validate this in your environment before rollout. Web search requests pass through your proxy to the Claude for Government service, and the service's onward call to the search provider originates from inside the FedRAMP High boundary.
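
The three kinds of egress allowlist entry can be sketched as a small matcher. This is an illustration, not the product's matching code, and the function name and hosts are hypothetical. The linked allowlist semantics are authoritative.

```python
def host_allowed(host, allowlist):
    """Hypothetical matcher for exact, "*.domain", and "*" entries."""
    for entry in allowlist or []:  # an empty or unset list allows nothing
        if entry == "*":
            return True
        if entry.startswith("*."):
            # Keep the leading dot so "badexample.com" does not match.
            if host.endswith(entry[1:]):
                return True
        elif host == entry:
            return True
    return False


allowlist = ["packages.example.gov", "*.example.com"]  # hypothetical entries
print(host_allowed("docs.example.com", allowlist))  # True
print(host_allowed("badexample.com", allowlist))  # False
print(host_allowed("packages.example.gov", None))  # False
```

The matcher applies only to the traffic the allowlist governs. Web search and connector traffic never reach this check, and the exception for older app versions is not modeled.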

### Approvals and Auto mode

By default, Claude for Government prompts the user for connector actions. In Claude Desktop 20.3155.0 or later, [some read-only tools](/docs/third-party/claude-desktop/configuration#read-only-tools-that-run-without-a-prompt), such as those of the Microsoft 365 connector, are an exception and run without a prompt. It also prompts for each web search and, in Cowork, when Claude asks to add another folder to the session.

In Chat and Cowork, Claude's file tools do not write outside the attached folders, the session's working folder, [memory](/docs/third-party/claude-desktop/data-storage#memory), and the folders listed in [**Allowed workspace folders**](/docs/government/config/settings#allowed-workspace-folders). Shell commands in Chat and Cowork run without a prompt because they run inside the sandbox virtual machine. Web page fetches in both also run without a prompt and are checked against the [egress allowlist](#network-egress-required-domains-and-proxies).

For most tools, users who see an approval prompt can choose **Always allow**, which suppresses that prompt for them going forward. Turning on the **Require approval for each search**, **Require approval for each fetch**, or **Require approval for each command** sub-setting on the **Web search**, **Web fetch**, or **Shell commands** card stops **Always allow** from suppressing that tool's prompts. In Chat on Claude Desktop versions earlier than 2.110.0, every shell command prompts regardless.
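
The prompt rules for the three built-in tools in Chat and Cowork can be summarized as a short decision function. This is a reading of the text, not product code. The function, tool, and surface names are hypothetical, and it assumes that web search still prompts with its **Require approval** sub-setting off until the user chooses **Always allow**.

```python
# Hypothetical labels; values reflect the defaults described for Chat and Cowork.
PROMPTS_BY_DEFAULT = {"web_search": True, "web_fetch": False, "shell": False}


def shows_prompt(tool, surface, app_version, require_approval, always_allow):
    """Hypothetical model of whether one tool call asks the user first."""
    # Chat before 2.110.0 prompts for every shell command regardless of settings.
    if tool == "shell" and surface == "chat" and app_version < (2, 110, 0):
        return True
    # The administrator's sub-setting overrides the user's "Always allow" choice.
    if require_approval:
        return True
    return PROMPTS_BY_DEFAULT[tool] and not always_allow


print(shows_prompt("web_search", "chat", (2, 110, 0), True, True))  # True
print(shows_prompt("web_search", "chat", (2, 110, 0), False, True))  # False
print(shows_prompt("shell", "cowork", (2, 110, 0), False, False))  # False
```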

By default, members cannot switch to [Auto mode](https://code.claude.com/docs/en/permission-modes), which Cowork shows as **Automatically approve**. When an administrator sets **Auto mode** to **Allowed** on the [Config](/docs/government/config/settings#auto-mode) page, Claude Desktop offers it in Cowork and in Code sessions, and members can switch the Claude Code command-line tool to it. On models that support it, new Code sessions in Claude Desktop 2.9939.2 or later and new interactive sessions in the Claude Code command-line tool 2.1.283 or later then start in Auto mode unless another mode is chosen. Cowork does not offer a bypass-permissions mode. For Code sessions and the command-line tool, see [**Bypass-permissions mode**](/docs/government/config/settings#bypass-permissions-mode).
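
To estimate which devices in an inventory would start new sessions in Auto mode, the conditions can be combined as in this sketch. The version thresholds come from this page. The function and surface names are hypothetical, and it assumes that version strings contain only numbers and dots and that Cowork offers Auto mode without starting in it.

```python
# Hypothetical surface labels mapped to the minimum versions given on this page.
MIN_VERSION = {"desktop_code": (2, 9939, 2), "cli_interactive": (2, 1, 283)}


def parse_version(text):
    """Split a dotted version into integers so components compare numerically."""
    return tuple(int(part) for part in text.split("."))


def starts_in_auto_mode(surface, version, allowed, model_supports, other_mode=False):
    """Hypothetical model of the starting mode for a new session."""
    minimum = MIN_VERSION.get(surface)
    if minimum is None:  # assumption: other surfaces do not start in Auto mode
        return False
    if not (allowed and model_supports) or other_mode:
        return False
    return parse_version(version) >= minimum


print(starts_in_auto_mode("desktop_code", "2.10000.0", True, True))  # True
print(starts_in_auto_mode("cli_interactive", "2.1.282", True, True))  # False
```

Comparing versions as integers matters here: as plain strings, `2.10000.0` sorts before `2.9939.2` even though it is the later version.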

* **Connectors an administrator adds.** For each of these connectors, the administrator can switch individual tools on or off under **Tool policy**. A tool that is on [needs approval](/docs/third-party/claude-desktop/configuration#tool-permissions-for-managed-mcp-servers) each time Claude uses it, with no lasting approval offered. A tool that is off is blocked. In both cases, the user's own controls for the tool are locked. Tools that are not listed in a connector's **Tool policy**, including tools the server adds later, have no rule from the organization: when Claude uses one, the user's own choices decide whether it asks first. A tool with the [**Widget tool** badge](/docs/government/connectors/overview#widget-tools) is treated as not listed while it is on. A connector's widgets can use unlisted tools without asking the user.
* **[Microsoft 365 connector](/docs/government/connectors/microsoft-365).** The connector is read-only unless an administrator selects write permissions under [**Access**](/docs/government/connectors/microsoft-365#write-access) on the **Microsoft 365** card. Apart from [**Optional tools**](/docs/government/connectors/microsoft-365#optional-tools), the card has no per-tool setting.
* **Can individual shell commands be allowlisted enterprise-wide?** Not in Chat or Cowork. Administrators can turn the built-in **Web search**, **Web fetch**, and **Shell commands** tools on or off, or require approval for them, but cannot allowlist individual commands within those tools. In Code sessions, the [Claude Code](/docs/government/config/settings#claude-code) section has no list of allowed commands. Permission rules in a Claude Code managed-settings file on the device can allow individual commands, but they apply in Code sessions only where your organization's Claude Code settings don't reach them, as [Code in Claude Desktop](#code-in-claude-desktop) describes.
* **Can Auto mode be disabled when a sensitive connector is attached?** Not for one connector alone. To keep Claude from using tools of a connector that an administrator adds, switch those tools off under **Tool policy** on the [Config](/docs/government/config/settings#tool-and-connector-cards) page.
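
The **Tool policy** rules for an administrator-added connector reduce to three outcomes, sketched here for a call that Claude makes. The dictionary layout, tool names, and function name are hypothetical and do not reflect how the Config page stores the policy.

```python
def tool_rule(tool, policy, widget_tools=frozenset()):
    """Hypothetical model of the rule that applies when Claude calls a tool."""
    state = policy.get(tool)  # None when the tool is not listed
    if state == "off":
        return "blocked"
    if state == "on" and tool not in widget_tools:
        return "approval on every use"
    # Unlisted tools, and widget tools that are on, have no organization rule.
    return "user's choice"


# Hypothetical connector tools and policy.
policy = {"read_ticket": "on", "delete_ticket": "off", "render_board": "on"}
widgets = {"render_board"}

print(tool_rule("read_ticket", policy, widgets))  # approval on every use
print(tool_rule("delete_ticket", policy, widgets))  # blocked
print(tool_rule("render_board", policy, widgets))  # user's choice
print(tool_rule("added_later", policy, widgets))  # user's choice
```

The last case shows why a policy may need another review when a server adds tools: a new tool starts with no rule from the organization.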

See [Connector tool policies for members](/docs/government/config/plugins-and-connectors#connector-tool-policies-for-members), [Tool and connector cards](/docs/government/config/settings#tool-and-connector-cards), and [Connectors](/docs/government/connectors/overview) for the available settings.

### Connectors

Connectors are called from the desktop application, outside the sandbox. The [built-in Microsoft 365 connector](/docs/government/connectors/microsoft-365#allow-outbound-network-access) and [administrator-added connectors](/docs/government/connectors/overview) call their endpoints directly from the user's device, through the system proxy where one is configured. OAuth tokens for both are stored on each user's device using operating system encryption (Keychain on macOS, DPAPI on Windows). A user's sign-in to a server that a plugin declares is stored differently, and on Windows and Linux it is not encrypted: see [Credentials](/docs/third-party/claude-desktop/data-storage#credentials). For administrator-added connectors, the bearer header entered on the Config page is delivered to each user's desktop.

The [**Let members add their own connectors**](/docs/government/config/settings#let-members-add-their-own-connectors) switch on the Config page controls whether end users can add local MCP servers of their own in Claude Desktop, under **Settings**, then **Developer**. It is off by default. The [**Let members add plugin marketplaces**](/docs/government/config/settings#let-members-add-plugin-marketplaces) and [**Let members add their own plugins**](/docs/government/config/settings#let-members-add-their-own-plugins) switches on the Config page are also off by default. Both need Claude Desktop 1.37937.0 or later; on earlier versions, members can add marketplaces and plugins.

Hook commands and local MCP servers run as programs under the user's own account, outside both the [sandbox virtual machine](#sandbox-and-isolation) and the [Code session sandbox](#code-in-claude-desktop). For the plugins an administrator adds, see [Plugins that run code](/docs/government/config/plugins-and-connectors#plugins-that-run-code).

Artifacts follow the same tool settings as Claude's direct connector calls: a connector tool that an administrator has switched off is refused, and a tool that requires approval on every use never runs from an artifact without the user's approval of that call.

### Telemetry and logging

To export telemetry to your own OpenTelemetry collector, set **Telemetry endpoint** on the [Config](/docs/government/config/settings#telemetry-endpoint) page. That export sends data only to the endpoint you configure. The **Telemetry content capture** setting on the [Config](/docs/government/config/settings#telemetry-content-capture) page adds prompt, response, and tool content to the export for the categories you select, and nothing is selected by default.

* **What does the service record about Claude Desktop setups?** The Claude for Government service records the app version, operating system, and installer type that each user runs. It logs counts of them by organization, so that Anthropic can see which organizations an update could affect. It also counts the names, not the values, of any [configuration profile](/docs/government/deploy-desktop/configure#deploy-to-your-fleet) settings that the app reports.
* **Is there an inline DLP or inspection point?** No. Claude for Government does not include an inline content-inspection or data loss prevention (DLP) gate. It also doesn't support routing Claude Desktop through an LLM gateway that your agency runs, and it doesn't issue API keys for model requests. The available inspection points are your own network proxy, which sees the traffic routed through it, and the desktop's OpenTelemetry export, which sends tool-call metadata (tool name, connector, outcome, duration, and approval status) to your collector for after-the-fact review. See [Export telemetry to your collector](/docs/third-party/claude-desktop/telemetry-export) for what the export can include.
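
As one example of after-the-fact review, this sketch counts successful tool calls that ran without a recorded user approval. It assumes your pipeline has already flattened each exported record into a dictionary. The field names, their values, and the sample records are all hypothetical; map them to the attributes your collector actually receives.

```python
from collections import Counter


def calls_without_approval(records):
    """Count successful calls per (connector, tool) that lack a user approval."""
    return Counter(
        (record["connector"], record["tool"])
        for record in records
        # Hypothetical field names and values.
        if record["outcome"] == "success" and record["approval"] != "approved"
    )


# Invented sample input, for illustration only.
sample = [
    {"connector": "tickets", "tool": "read", "outcome": "success", "approval": "none"},
    {"connector": "tickets", "tool": "read", "outcome": "success", "approval": "none"},
    {"connector": "tickets", "tool": "edit", "outcome": "success", "approval": "approved"},
    {"connector": "tickets", "tool": "edit", "outcome": "error", "approval": "none"},
]

print(dict(calls_without_approval(sample)))  # {('tickets', 'read'): 2}
```

A report like this detects activity after it happens; it does not block a call.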

Chat and Cowork sessions write a [local audit log](/docs/third-party/claude-desktop/data-storage#session-audit-log) to the user's disk recording prompt text, Claude's responses, tool inputs and results, and permission decisions. The app doesn't send that log off the device. Server-side, the [Compliance API](/docs/government/org-admin/compliance-api) records identity and configuration events but never tool calls or conversation content.

### Data storage and retention

In Claude for Government, conversation content stays on the user's device. If you select content categories in the **Telemetry content capture** setting on the [Config](/docs/government/config/settings#telemetry-content-capture) page, Claude Desktop also sends the selected prompt, response, and tool content to your own OpenTelemetry collector, and never to Anthropic. Model requests are proxied through the Claude for Government service to the model endpoint inside the FedRAMP High boundary, and the service records only per-request metadata, not content.

* **Can Anthropic view conversations?** No. Chat transcripts are stored on the user's workstation, and the Claude for Government service does not log request or response bodies. Inference requests pass through the service to the model endpoint but are not retained. For conversations from Claude for Government Web, see [Records from the web app](/docs/government/moving-from-web#records-from-the-web-app).
* **Where on the device is conversation content stored?** Conversation content lives under the [application data directory](/docs/third-party/claude-desktop/data-storage#where-data-lives) (`%LOCALAPPDATA%\Claude-3p` on Windows, `~/Library/Application Support/Claude-3p` on macOS, `~/.config/Claude-3p` on Linux). Code session transcripts live in Claude Code's own folder in the user's home directory (`~/.claude/projects`). The application does not encrypt these files itself, so encryption at rest depends on the workstation's full-disk encryption, such as BitLocker, FileVault, or LUKS. The operating system encryption that protects connector credentials, described under [Connectors](#connectors), does not apply to conversation content. A crash can also leave an unencrypted [crash dump](/docs/third-party/claude-desktop/data-storage#crash-files) in the application data directory, and the dump can hold conversation text or a credential.
* **Is local history kept separate for each organization?** No. Claude Desktop keeps conversation history in the application data directory of the operating system account in use on the device, and it does not divide that history by the Claude for Government organization or tenant the user signs in to. A user who is moved to another organization, or who signs in to a second tenant from the same operating system account, sees the same conversations and projects as before. The Claude Desktop [configuration reference](/docs/third-party/claude-desktop/configuration#deploymentorganizationuuid) lists a `deploymentOrganizationUuid` key that separates local data by organization in other deployments. That key does not apply to Claude for Government, so leave it out of your [configuration profile](/docs/government/deploy-desktop/configure#deploy-to-your-fleet).
* **Projects.** A project in Claude for Government is stored in the application data directory on the user's own device, together with any instructions, links, and folder references the user adds to it. Files added to a project stay on the user's local disk; there is no service-side project store, and files are not vectorized or indexed. Claude reads them directly from disk on demand with its file tools. The project's [memory](/docs/third-party/claude-desktop/data-storage#memory) carries short notes between sessions, such as preferences and decisions. Content Claude reads from those files is handled like the rest of the conversation: inference requests pass through the Claude for Government service to the model endpoint but are not retained.
* **Can the local data location be changed for backup or sync?** The application data directory cannot be moved. It is fixed for each user, outside the Windows roaming profile, and conversations and projects do not sync between devices. To back up a user's data or move it to a new device, copy [the folders that hold it](/docs/third-party/claude-desktop/move-to-new-device#copy-the-data-to-the-new-device) with your endpoint management tools. On the new device, the copy replaces any Claude Desktop data already there. To clear a user's data from a device, see [Removing data](/docs/third-party/claude-desktop/data-storage#removing-data).
* **Can users export their data to another device?** Yes, where an administrator turns on [**Export and import between computers**](/docs/government/config/settings#export-and-import-between-computers), which is off by default. The user saves an unencrypted [zip file of their computer account's Claude Desktop data](/docs/government/desktop/import#whose-data-the-zip-file-holds), and any user in the same tenant who has the setting on can import it. The file does not pass through the Claude for Government service, and the service keeps no record of exports or imports. If you set a [**Telemetry endpoint**](/docs/government/config/settings#telemetry-endpoint), your collector receives a `custom3p_device_transfer_completed` log record for each saved export and each finished import, with the user, the direction, and the number of sessions. The collector receives none of these records while [**Application event level (Claude Desktop)**](/docs/government/config/settings#application-event-level-claude-desktop) is **Off**.
* **Can administrators have idle conversations deleted automatically?** No. The Config page has no setting for this. The [session retention keys](/docs/third-party/claude-desktop/data-storage#automatic-deletion-of-idle-sessions) used in other Claude Desktop deployments, such as `chatSessionRetentionDays`, do not apply to Claude for Government, so leave them out of your [configuration profile](/docs/government/deploy-desktop/configure#deploy-to-your-fleet). Users can [delete inactive chats and Cowork tasks in bulk](/docs/third-party/claude-desktop/data-storage#how-users-free-up-disk-space).

* **Can administrators place a legal hold on conversations?** No. The admin portal has no hold, and no setting stops users from deleting their own history. To keep a copy of a user's history, [back up the user's data](#can-the-local-data-location-be-changed-for-backup-or-sync). For data from the web app, see [Records from the web app](/docs/government/moving-from-web#records-from-the-web-app).
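
Two of the answers above name keys to leave out of the configuration profile. The following is a minimal sketch of a pre-deployment check for them, assuming you have converted the profile to JSON; the function name and the `exampleSetting` key are hypothetical.

```python
import json

# Keys this page names as not applying to Claude for Government.
# This page names only one session retention key; add the others yourself.
INAPPLICABLE_KEYS = {"deploymentOrganizationUuid", "chatSessionRetentionDays"}


def find_inapplicable_keys(profile_json: str) -> list:
    """Return the inapplicable keys found at any depth (hypothetical helper)."""
    found = set()

    def walk(node):
        if isinstance(node, dict):
            found.update(INAPPLICABLE_KEYS.intersection(node))
            for value in node.values():
                walk(value)
        elif isinstance(node, list):
            for item in node:
                walk(item)

    # Assumption: the profile has been converted to JSON.
    walk(json.loads(profile_json))
    return sorted(found)


# "exampleSetting" is a hypothetical placeholder, not a real key.
sample = '{"exampleSetting": true, "chatSessionRetentionDays": 30}'
print(find_inapplicable_keys(sample))  # ['chatSessionRetentionDays']
```

The check walks nested objects and lists so that it does not depend on where the keys sit in the profile.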
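
Because the service keeps no record of exports or imports, a review of device transfers relies on your own collector. The following sketch totals transferred sessions per user and direction, assuming the collector can write one JSON object per line. The field names (`event`, `user`, `direction`, `sessions`) and the values `export` and `import` are assumptions; map them to the fields your collector actually stores.

```python
import json
from collections import Counter

TRANSFER_EVENT = "custom3p_device_transfer_completed"


def sessions_by_user_and_direction(lines):
    """Sum session counts per (user, direction) pair (hypothetical helper)."""
    totals = Counter()
    for line in lines:
        record = json.loads(line)
        # Assumption: the field names below are placeholders for your schema.
        if record.get("event") != TRANSFER_EVENT:
            continue
        totals[(record["user"], record["direction"])] += record["sessions"]
    return totals


# Illustrative records with made-up users and counts.
log_lines = [
    json.dumps({"event": TRANSFER_EVENT, "user": "a", "direction": "export", "sessions": 4}),
    json.dumps({"event": TRANSFER_EVENT, "user": "a", "direction": "export", "sessions": 2}),
    json.dumps({"event": TRANSFER_EVENT, "user": "b", "direction": "import", "sessions": 6}),
    json.dumps({"event": "some_other_event"}),
]
print(dict(sessions_by_user_and_direction(log_lines)))
```

An empty result does not show that no transfers happened, because no records arrive while **Application event level (Claude Desktop)** is **Off**.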

### Web search and web fetch

Web search is operated by Anthropic inside the Claude for Government FedRAMP High boundary, and the search provider's API is the one case where traffic egresses that boundary. Anthropic has a zero-data-retention agreement with the search provider. Web search is built in and does not require a separate connector. To enable the **Web search** card on the [Config](/docs/government/config/settings#web-search) page, an administrator must first acknowledge a disclosure covering this data flow.

The **Require approval for each search** setting is on by default. Claude transforms each query into a generic, de-identified search request and shows the user the exact text, and by default the user approves it before it is sent. The [Web search and web fetch](/docs/third-party/claude-desktop/web-tools) page covers how web search is configured in other Claude Desktop deployments; the search path described here is specific to Claude for Government.
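
The controls above can be modeled as two gates in front of the search provider's API. This is an illustrative sketch, not the product's implementation: the function, its parameters, and the callbacks are hypothetical, and the input is assumed to be the request after de-identification.

```python
def run_search(request_text, search_enabled, ask_user, send, require_approval=True):
    """Return the provider's response, or None if nothing was sent (hypothetical)."""
    # Gate 1: an administrator has acknowledged the disclosure and enabled search.
    if not search_enabled:
        return None
    # Gate 2: approval is on by default, and the user sees the exact text.
    if require_approval and not ask_user(request_text):
        return None
    # Assumption: request_text is already generic and de-identified.
    return send(request_text)


sent = []


def fake_send(text):
    # Stand-in for the search provider's API; records what would leave the boundary.
    sent.append(text)
    return "results"


run_search("generic query", True, ask_user=lambda text: False, send=fake_send)
print(sent)  # []
```

In this model, the text shown for approval and the text sent are the same value, so the user approves exactly what leaves the boundary.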

In Chat and Cowork, every web page fetch is checked against your egress allowlist before the request is made, and redirects are re-checked against the allowlist on each hop. See [Web search and web fetch](/docs/third-party/claude-desktop/web-tools). Allowlist entries match by name, not by the address a name resolves to; see **Allowed network hosts** on the [Config](/docs/government/config/settings#allowed-network-hosts) page.
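
A minimal sketch of this per-hop check follows. It is not the product's implementation: the function names, the hosts, and the hop limit are the example's own, `is_allowed` stands in for the allowlist check, and `get` stands in for an HTTP client with automatic redirects turned off.

```python
from urllib.parse import urljoin, urlsplit

REDIRECT_CODES = {301, 302, 303, 307, 308}


def fetch_checked(url, is_allowed, get, max_hops=10):
    """Follow redirects, checking each host before its request (hypothetical)."""
    for _ in range(max_hops + 1):
        # Match on the name in the URL; no DNS lookup takes place here.
        host = urlsplit(url).hostname
        if not is_allowed(host):
            raise PermissionError(f"blocked host: {host}")
        status, location = get(url)
        if status not in REDIRECT_CODES:
            return url
        # A Location header can be relative, so resolve it against the current URL.
        url = urljoin(url, location)
    raise RuntimeError("too many redirects")


# Hypothetical responses: URL -> (status code, Location header).
RESPONSES = {
    "https://docs.agency.example/old": (301, "/new"),
    "https://docs.agency.example/new": (200, None),
    "https://docs.agency.example/out": (302, "https://other.example/"),
}
ALLOWED = {"docs.agency.example"}  # a sample list with one exact hostname entry

print(
    fetch_checked(
        "https://docs.agency.example/old", ALLOWED.__contains__, RESPONSES.__getitem__
    )
)
# https://docs.agency.example/new
```

In this example, fetching `/out` fails on the second hop, before any request reaches `other.example`. Checking only the first URL would let an allowed host redirect the fetch to a host outside the allowlist.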

### Chat and Cowork differences

Chat and Cowork share one list of projects. Projects are not shared between users. Chat conversations in a project can read the project's [memory](/docs/third-party/claude-desktop/data-storage#memory). See [Data storage and retention](#data-storage-and-retention) for where project contents are stored.

Artifacts are available in both Chat and Cowork. An artifact is an interactive page that Claude writes and the Claude Desktop application displays on the user's device, outside the sandbox, so artifacts remain available even when **Advanced file analysis in Chat** is off.

The designs and decks that users make with [Design and Slides](/docs/government/desktop/design-and-slides) open on the user's device, outside the sandbox, and Claude Desktop stores them in the [application data directory](#data-storage-and-retention).

In Chat and Cowork, Claude creates files on the user's device in places such as these:

* A folder the user attached to a Cowork task.
* The working folder that each task or conversation has inside the [application data directory](#data-storage-and-retention).
* For artifacts, the user files directory (default `~/Claude`).

A user who wants results in a particular folder attaches that folder to the task and asks Claude to save the files there. Shell commands run inside the sandbox virtual machine, and on the device they can write only to the attached folders and the task's working folder. A file that a command writes anywhere else in the virtual machine, for example under `/tmp`, does not appear in any folder on the device. See [Chat in Claude Desktop](/docs/third-party/claude-desktop/chat#what-a-chat-conversation-can-reach) for what a Chat conversation can reach, and [User identity and local data](/docs/third-party/claude-desktop/data-storage) for the folder layout.
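
The rule for shell command output can be sketched as a path check. The folder paths and the function name below are hypothetical and do not reflect the sandbox's actual layout, and the sketch ignores symbolic links.

```python
import posixpath
from pathlib import PurePosixPath


def appears_on_device(path, attached_folders, working_folder):
    """Return True if a file written at `path` reaches the device (hypothetical)."""
    # Collapse "." and ".." so a path cannot climb out of a folder unnoticed.
    target = PurePosixPath(posixpath.normpath(path))
    folders = [PurePosixPath(f) for f in [*attached_folders, working_folder]]
    return any(folder in target.parents for folder in folders)


# Assumption: placeholder paths, not the sandbox's real mount points.
ATTACHED = ["/mnt/reports"]
WORKING = "/mnt/task"

print(appears_on_device("/mnt/reports/summary.csv", ATTACHED, WORKING))  # True
print(appears_on_device("/tmp/summary.csv", ATTACHED, WORKING))  # False
```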

## Claude Code command-line tool

The answers below cover the standalone Claude Code command-line tool when it signs in through Claude for Government, as [Connect Claude Code to Claude for Government](/docs/government/deploy-claude-code/configure) describes. For Code sessions inside Claude Desktop, see [Code in Claude Desktop](#code-in-claude-desktop). For settings that govern the tool, such as [**Shell command sandbox**](/docs/government/config/settings#shell-command-sandbox), see [Claude Code](/docs/government/config/settings#claude-code) on the Available settings page.

* **Which domains does Claude Code need to reach?** Claude Code needs the Claude for Government gateway address in the managed settings from [Connect Claude Code to Claude for Government](/docs/government/deploy-claude-code/configure#the-managed-settings), over HTTPS on port 443, for sign-in, organization settings, and model inference. Sign-in finishes in the user's browser, which needs the Claude for Government host, its sign-in service, and your agency's identity provider, as it does for Claude Desktop. From the user's device, Claude Code also reaches the address of each connector an administrator applies to **Claude Code** on the **Connectors** card, plus that connector's sign-in service when the connector uses OAuth. Before sign-in, the [managed settings](/docs/government/deploy-claude-code/configure#before-sign-in) turn off Claude Code's background connections (release notes, update checks, and the official plugin marketplace).
* **Does Claude Code send telemetry to Anthropic?** No. The managed settings in [Connect Claude Code to Claude for Government](/docs/government/deploy-claude-code/configure#the-managed-settings) turn off Claude Code's usage telemetry and error reporting to Anthropic from the first launch, and the organization's settings keep them off after sign-in.
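
The destinations Claude Code itself reaches can be collected into a list for a firewall review. This is a minimal sketch, assuming every address is an HTTPS URL; the hosts, the connector fields (`url`, `oauth_url`), and the function name are hypothetical. It does not cover the hosts the browser needs to finish sign-in.

```python
from urllib.parse import urlsplit


def device_destinations(gateway_url, connectors):
    """Return sorted, unique (host, port) pairs (hypothetical helper)."""
    urls = [gateway_url]
    for connector in connectors:
        urls.append(connector["url"])
        # Only connectors that use OAuth add a sign-in service.
        if connector.get("oauth_url"):
            urls.append(connector["oauth_url"])
    destinations = set()
    for url in urls:
        parts = urlsplit(url)
        # Assumption: HTTPS, so port 443 unless the URL names another port.
        destinations.add((parts.hostname, parts.port or 443))
    return sorted(destinations)


# Placeholder addresses; use the values from your managed settings and Connectors card.
GATEWAY = "https://gateway.agency.example"
CONNECTORS = [
    {"url": "https://wiki.agency.example/connector"},
    {"url": "https://tickets.example:8443", "oauth_url": "https://login.tickets.example"},
]

for host, port in device_destinations(GATEWAY, CONNECTORS):
    print(f"{host}:{port}")
```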